# Client Best Practices
Source: https://modelcontextprotocol.io/docs/2026-07-28/develop/clients/client-best-practices

Patterns for scaling MCP host applications across many servers and tools.

As MCP host applications, such as agents, connect to more MCP servers and accumulate access to hundreds or thousands of tools, naive approaches to tool management break down. Loading every tool definition into the model's context window upfront wastes tokens, increases latency, and degrades model performance. Passing large intermediate results through the model between sequential tool calls compounds the problem.

Two patterns address these challenges: **progressive discovery**, which controls *when* tool definitions enter context, and **programmatic tool calling**, which controls *how* tools are invoked.

## Progressive Tool Discovery

Naive MCP host implementations pass the tool definitions of every connected server directly to the model at the start of each conversation. For a handful of tools, this is perfectly reasonable. But when a host has access to dozens of servers exposing hundreds of tools, those definitions alone can consume the majority of the context window before the model has even read the user's message.

![Comparison of loading all tools upfront versus discovering tools on demand. The upfront approach consumes \~150,000 tokens on definitions alone, while progressive discovery uses \~2,000 tokens by loading only what the task requires.](https://mintcdn.com/mcp/JXfd5cBmEUh_qPUI/images/progressive-discovery.svg?fit=max\&auto=format\&n=JXfd5cBmEUh_qPUI\&q=85\&s=db39f47006107f04af43b5eeae2d6022)

Progressive discovery avoids this:

* The host fetches tool definitions via `tools/list` as normal, but defers injecting them into the model's context.
* The host provides a lightweight `search_tools` meta-tool to the model.
* The host loads full definitions into context only as needed.

### When to Use Progressive Discovery

Progressive discovery pays off when tool definitions occupy a significant share of the context window. For a
small tool set with compact definitions, loading everything upfront is fine. We recommend that clients use a
threshold to decide when to switch:

* Express the threshold as a percentage of the context window, for example 1% to 5%.
* Load tool definitions upfront while they fit under the threshold. Once they reach it, switch to progressive discovery.
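
The threshold check can be sketched as follows. The function names, the 2% default, and the four-characters-per-token estimate are assumptions for illustration; a real host would use its provider's token counter.

```typescript
// The subset of an MCP tool definition used in this sketch.
interface ToolDefinition {
  name: string;
  description: string;
  inputSchema: object;
}

type LoadingMode = "eager" | "progressive";

// Assumption: about 4 characters per token. Replace with a real tokenizer.
function estimateTokens(tool: ToolDefinition): number {
  return Math.ceil(JSON.stringify(tool).length / 4);
}

// Hypothetical helper: returns "progressive" once definitions reach the budget.
function chooseLoadingMode(
  tools: ToolDefinition[],
  contextWindowTokens: number,
  thresholdFraction = 0.02, // assumed default within the 1% to 5% range
): LoadingMode {
  const budget = contextWindowTokens * thresholdFraction;
  let used = 0;
  for (const tool of tools) {
    used += estimateTokens(tool);
    if (used >= budget) return "progressive";
  }
  return "eager";
}
```

With a 200,000-token window and a 2% threshold, the budget for definitions is 4,000 tokens.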

### Choosing a Discovery Strategy

When the model invokes `search_tools`, the host needs a strategy for matching the query to tools:

* **Keyword-based**: Keyword matching (BM25, regex). Simple and effective, particularly for descriptive tool names and descriptions.
* **Embedding-based**: Vector-similarity retrieval over tool descriptions. Handles synonyms and semantic matching better.
* **Subagent-based**: A secondary model, often a small and fast model such as Claude Haiku or Gemini Flash, selects tools for the task. This usually works very well but can be more costly than embedding-based or keyword-based solutions.
* **Hybrid**: Combine approaches, for example by scoring across keyword and embedding rankings, or by choosing
  a different strategy per use case or query.
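
One possible way to score across keyword and embedding rankings is reciprocal rank fusion, which combines rank positions and so avoids comparing scores on different scales. This is a minimal sketch: the choice of fusion method, the `fuseRankings` name, the constant `k = 60`, and the sample rankings are all assumptions.

```typescript
// Hypothetical helper: reciprocal rank fusion over lists of tool names.
// Each list adds 1 / (k + rank) to a tool's score, with rank starting at 1.
function fuseRankings(rankings: string[][], limit: number, k = 60): string[] {
  const scores = new Map<string, number>();
  for (const ranking of rankings) {
    ranking.forEach((toolName, index) => {
      const previous = scores.get(toolName) ?? 0;
      scores.set(toolName, previous + 1 / (k + index + 1));
    });
  }
  return [...scores.entries()]
    .sort((a, b) => b[1] - a[1]) // highest fused score first
    .slice(0, limit)
    .map(([toolName]) => toolName);
}

// Illustrative rankings, best match first.
const keywordRanking = [
  "salesforce_upsertRecord",
  "salesforce_updateRecord",
  "ticketing_createIssue",
];
const embeddingRanking = [
  "salesforce_updateRecord",
  "logging_getLogs",
  "salesforce_upsertRecord",
];

const topTools = fuseRankings([keywordRanking, embeddingRanking], 2);
```

Tools that rank well in both lists rise to the top: here `salesforce_updateRecord` (1/62 + 1/61) edges out `salesforce_upsertRecord` (1/61 + 1/63).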

Some model providers already offer built-in tool search. For example, [OpenAI](https://developers.openai.com/api/docs/guides/tools-tool-search) and [Anthropic](https://platform.claude.com/docs/en/agents-and-tools/tool-use/tool-search-tool) support this natively; check your provider's documentation for an equivalent. When available, you may prefer the platform's tool search over a custom implementation. Build your own when the provider doesn't offer one or when you need specialized retrieval logic (e.g., domain-specific ranking or access-control filtering).

The three-layer pattern below illustrates a custom search-based approach in detail, but the layered principle (catalog, inspect, execute) applies regardless of retrieval mechanism.

### Using Progressive Discovery

One common implementation for progressive discovery uses a search-based three-layer approach:

**Layer 1: Catalog.** The host exposes a small set of meta-tools for searching available capabilities. A `search_tools` tool accepts a natural-language query and returns matching tool names with brief descriptions.

```typescript theme={null}
// The model calls a lightweight search tool
search_tools({ query: "update salesforce record" })

// Returns concise matches: names and one-line descriptions only
→ [
    { name: "salesforce_updateRecord", description: "Update fields on a Salesforce object" },
    { name: "salesforce_upsertRecord", description: "Insert or update based on external ID" }
  ]
```

**Layer 2: Inspect.** Once the model identifies a candidate, it fetches the full definition (input schema, output schema, documentation) for that tool only.

```typescript theme={null}
// The model inspects only the tool it needs
get_tool_details({ name: "salesforce_updateRecord" });
```

This returns the complete schema for a single tool:

```json theme={null}
{
  "name": "salesforce_updateRecord",
  "description": "Updates a record in Salesforce",
  "inputSchema": {
    "type": "object",
    "properties": {
      "objectType": {
        "type": "string",
        "description": "Salesforce object type"
      },
      "recordId": { "type": "string", "description": "Record ID to update" },
      "data": { "type": "object", "description": "Fields to update" }
    },
    "required": ["objectType", "recordId", "data"]
  }
}
```

**Layer 3: Execute.** The model calls the tool with full knowledge of its interface, having loaded only the definitions it needed.

This pattern reduces token usage dramatically and can improve tool selection accuracy: the model focuses on a few relevant tools rather than scanning hundreds of irrelevant ones. Other discovery strategies (embeddings, subagents, etc.) follow the same layered principle but substitute different retrieval mechanisms in the catalog layer.
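
A host-side sketch of the three layers might look like this. It assumes simple term-overlap scoring in the catalog layer, a `call_tool` meta-tool for execution, and a hypothetical `Dispatcher` callback that sends the actual `tools/call` request.

```typescript
interface ToolDefinition {
  name: string;
  description: string;
  inputSchema: object;
}

// Hypothetical: forwards a call to the MCP server that owns the tool.
type Dispatcher = (name: string, args: unknown) => Promise<unknown>;

// Splits camelCase and punctuation so "getLogs" matches the term "logs".
const tokenize = (text: string): string[] =>
  text
    .replace(/([a-z])([A-Z])/g, "$1 $2")
    .toLowerCase()
    .split(/[^a-z0-9]+/)
    .filter((term) => term.length > 0);

class ToolCatalog {
  private readonly tools = new Map<string, ToolDefinition>();
  private readonly dispatch: Dispatcher;

  constructor(definitions: ToolDefinition[], dispatch: Dispatcher) {
    for (const tool of definitions) this.tools.set(tool.name, tool);
    this.dispatch = dispatch;
  }

  // Layer 1: names and descriptions only, ranked by matching query terms.
  search_tools(input: { query: string }, limit = 5) {
    const terms = tokenize(input.query);
    return [...this.tools.values()]
      .map((tool) => {
        const words = new Set(tokenize(`${tool.name} ${tool.description}`));
        return { tool, score: terms.filter((t) => words.has(t)).length };
      })
      .filter(({ score }) => score > 0)
      .sort((a, b) => b.score - a.score)
      .slice(0, limit)
      .map(({ tool }) => ({ name: tool.name, description: tool.description }));
  }

  // Layer 2: the full definition for one tool.
  get_tool_details(input: { name: string }): ToolDefinition {
    const tool = this.tools.get(input.name);
    if (!tool) throw new Error(`Unknown tool: ${input.name}`);
    return tool;
  }

  // Layer 3: execute, rejecting names that are not in the catalog.
  async call_tool(input: { name: string; args: unknown }): Promise<unknown> {
    this.get_tool_details({ name: input.name });
    return this.dispatch(input.name, input.args);
  }
}
```

Swapping in embeddings or a subagent changes only `search_tools`; the inspect and execute layers stay the same.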

### Dynamic Server Management

Progressive discovery extends beyond individual tools to entire servers. Rather than connecting to every configured server at startup, a host can:

1. Maintain a registry of available servers and their high-level descriptions.
2. Connect to a server only when the model determines it needs that server's capabilities.
3. Disconnect servers that are no longer relevant to the current task, freeing context.

```mermaid theme={null}
sequenceDiagram
    participant Model
    participant Host
    participant Registry
    participant Server

    Model->>Host: search_available_servers("CRM")
    Host->>Registry: Query available servers
    Registry-->>Host: Salesforce server (not connected)
    Host-->>Model: Salesforce server available

    Model->>Host: enable_server("salesforce")
    Host->>Server: server/discover
    Server-->>Host: Supported versions + capabilities
    Host->>Server: tools/list
    Server-->>Host: Tool definitions
    Host-->>Model: Salesforce server connected

    Note over Model: Task complete

    Model->>Host: disable_server("salesforce")
    Host-->>Model: Server disconnected, context freed
```

This works especially well for general-purpose agents, where the user's intent isn't known upfront. The agent starts with a minimal set of always-on servers and connects others as needed. Combined with [agent skills](/docs/2026-07-28/develop/build-with-agent-skills), a skill file can declare which MCP servers it needs, and the host connects them only when that skill is invoked.
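
The registry behind these meta-tools could be sketched as below. The `Connection` and `ServerEntry` types and the `enableForSkill` helper are hypothetical stand-ins for your MCP client and skill loader, and the sketch assumes calls arrive one at a time.

```typescript
// Hypothetical wrapper around an MCP client for one server.
interface Connection {
  listTools(): Promise<string[]>; // tool names from tools/list
  close(): Promise<void>; // releases host-side transport resources
}

interface ServerEntry {
  description: string;
  connect(): Promise<Connection>;
}

class ServerRegistry {
  private readonly entries: Map<string, ServerEntry>;
  private readonly active = new Map<string, { conn: Connection; tools: string[] }>();

  constructor(entries: Map<string, ServerEntry>) {
    this.entries = entries;
  }

  // Searches registry metadata only; no server is contacted.
  search_available_servers(query: string) {
    const needle = query.toLowerCase();
    return [...this.entries.entries()]
      .filter(([id, e]) => `${id} ${e.description}`.toLowerCase().includes(needle))
      .map(([id, e]) => ({ id, description: e.description, connected: this.active.has(id) }));
  }

  async enable_server(id: string): Promise<void> {
    if (this.active.has(id)) return; // already connected
    const entry = this.entries.get(id);
    if (!entry) throw new Error(`Unknown server: ${id}`);
    const conn = await entry.connect();
    try {
      this.active.set(id, { conn, tools: await conn.listTools() });
    } catch (error) {
      await conn.close(); // do not leak a half-initialized connection
      throw error;
    }
  }

  async disable_server(id: string): Promise<void> {
    const current = this.active.get(id);
    if (!current) return;
    this.active.delete(id);
    await current.conn.close();
  }

  // Hypothetical: connect the servers a skill declares when it is invoked.
  async enableForSkill(requiredServers: string[]): Promise<void> {
    for (const id of requiredServers) await this.enable_server(id);
  }

  activeTools(): string[] {
    const names: string[] = [];
    for (const { tools } of this.active.values()) names.push(...tools);
    return names;
  }
}
```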

### Implementation Guidelines

When implementing progressive discovery:

| Guideline | Rationale |
| - | - |
| **Offer multiple detail levels** | Let the model choose between name-only, name-and-description, or full-schema responses. |
| **Cache tool definitions** | Once fetched from a server, memoize the definition host-side so re-injecting it later doesn't need another `tools/list` round trip. This is separate from what's currently in the model's context. |
| **Refresh on `list_changed`** | If the server declares `listChanged: true` for tools, open a [`subscriptions/listen`](/specification/2026-07-28/basic/patterns/subscriptions) stream with `toolsListChanged: true`, and re-index the search catalog when the server sends `notifications/tools/list_changed`. |
| **Group tools by server** | Present tools organized by their source server so the model can reason about related capabilities. |
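
The detail-level and grouping guidelines can share one formatting step, sketched here. The level names, the `CatalogEntry` type, and `describeTools` are assumptions rather than protocol features.

```typescript
interface ToolDefinition {
  name: string;
  description: string;
  inputSchema: object;
}

// Hypothetical: a cached definition tagged with its source server.
interface CatalogEntry {
  server: string;
  tool: ToolDefinition;
}

type DetailLevel = "name" | "description" | "full";

function project(tool: ToolDefinition, level: DetailLevel): Partial<ToolDefinition> {
  if (level === "name") return { name: tool.name };
  if (level === "description") {
    return { name: tool.name, description: tool.description };
  }
  return tool;
}

// Groups tools by server, keeping only the fields the model asked for.
function describeTools(entries: CatalogEntry[], level: DetailLevel) {
  const groups = new Map<string, Partial<ToolDefinition>[]>();
  for (const { server, tool } of entries) {
    const group = groups.get(server) ?? [];
    group.push(project(tool, level));
    groups.set(server, group);
  }
  return [...groups.entries()].map(([server, tools]) => ({ server, tools }));
}
```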

### Caching

Each list result (such as `tools/list`), as well as each `server/discover` and
`resources/read` result, carries `ttlMs` and `cacheScope` hints. Follow them as defined in the
specification's [caching utility](/specification/2026-07-28/server/utilities/caching). In particular,
treat a cached list as stale once a `list_changed` notification arrives, even before its TTL
expires.
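
A minimal sketch of the two expiry paths, TTL and notification, is shown here. The `ListCache` class and its injectable clock are assumptions. It does not interpret `cacheScope`; the caller is expected to choose cache keys that respect the scope rules in the specification.

```typescript
// Hypothetical host-side cache for list results.
class ListCache<T> {
  private readonly entries = new Map<string, { value: T; expiresAt: number }>();
  private readonly now: () => number;

  // The clock is injectable so expiry can be tested without waiting.
  constructor(now: () => number = () => Date.now()) {
    this.now = now;
  }

  set(key: string, value: T, ttlMs: number): void {
    this.entries.set(key, { value, expiresAt: this.now() + ttlMs });
  }

  // Returns undefined on a miss or once the TTL has elapsed.
  get(key: string): T | undefined {
    const entry = this.entries.get(key);
    if (!entry) return undefined;
    if (this.now() >= entry.expiresAt) {
      this.entries.delete(key);
      return undefined;
    }
    return entry.value;
  }

  // Call when a list_changed notification arrives, regardless of TTL.
  invalidate(key: string): void {
    this.entries.delete(key);
  }
}
```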

### Interaction with Prompt Caching

Most providers cache the prompt prefix, including the `tools` array. Adding or removing tool
definitions mid-conversation invalidates that cache, and the resulting miss can cost more than
removing the definitions saved. To preserve caching:

* Append newly discovered definitions after the cache breakpoint rather than re-sorting the
  `tools` array, or route every call through a single stable `call_tool({name, args})` meta-tool
  so the array never changes.
* Treat server disconnection as a conversation-boundary operation rather than a per-turn one.
* Consult your provider's caching documentation alongside the tool-search links above.
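
The stable meta-tool option might look like the sketch below: the `tools` array is fixed, and discovered definitions are only ever appended to the message history. The request and message shapes and the `PromptBuilder` class are hypothetical, not any provider's API.

```typescript
// Hypothetical, provider-neutral shapes.
interface ToolSummary {
  name: string;
  description: string;
}
interface Message {
  role: "user" | "assistant" | "tool";
  content: string;
}

// Never changes during a conversation, so it stays in the cached prefix.
const STABLE_TOOLS: readonly ToolSummary[] = Object.freeze([
  { name: "search_tools", description: "Find tools matching a query" },
  { name: "get_tool_details", description: "Fetch one tool's full definition" },
  { name: "call_tool", description: "Invoke a tool by name with args" },
]);

class PromptBuilder {
  private readonly messages: Message[] = [];
  private readonly loaded = new Set<string>();

  addMessage(message: Message): void {
    this.messages.push(message);
  }

  // Appends a discovered definition once; earlier messages are never edited.
  addDefinition(definition: ToolSummary & { inputSchema: object }): void {
    if (this.loaded.has(definition.name)) return;
    this.loaded.add(definition.name);
    this.messages.push({ role: "tool", content: JSON.stringify(definition) });
  }

  build() {
    return { tools: STABLE_TOOLS, messages: [...this.messages] };
  }
}
```

Because each request extends the previous one, everything sent before a discovery remains an unchanged prefix.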

## Programmatic Tool Calling / Code Mode

With direct tool calling, every tool invocation is a round trip: the model generates a tool call, the client executes it, and the full result flows back into the model's context. When a task requires chaining multiple tools (read a document, transform it, write it somewhere else), each intermediate result passes through the model, consuming tokens and adding latency even when the model has no need to read it.

Programmatic tool calling (sometimes called "code mode") lets clients **compose tool calls**. Instead of calling tools directly, the model writes code that calls tools. The code executes in a sandboxed environment, and only the final result returns to the model.

This keeps intermediate results out of the context window, but it requires clients to implement a
sandbox environment.

![Comparison of direct tool calling versus programmatic tool calling. Direct calling passes every intermediate result through the model (\~100K+ tokens). Programmatic calling sends a \~200-token script to a sandbox, which executes the tool calls and returns a \~15-token summary.](https://mintcdn.com/mcp/JXfd5cBmEUh_qPUI/images/programmatic-tool-calling.svg?fit=max\&auto=format\&n=JXfd5cBmEUh_qPUI\&q=85\&s=a2be82d097bb7cd7c7fd415918b1571d)

### How It Works

The host converts MCP tool schemas into a typed API available inside a sandbox. When the model needs tools, it writes a script and executes it.

**Step 1: Generate a programmatic API from MCP schemas.** The host reads each server's tool definitions and produces typed functions based on each tool's arguments and `outputSchema`:

```typescript theme={null}
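// Bridge injected by the host; this signature is assumed from the calls below
declare const mcp: {
  callTool<T>(name: string, input: unknown): Promise<T>;
};

// Auto-generated from the Logging MCP server's tool schema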
interface LogEntry {
  timestamp: string;
  message: string;
  level: string;
}

function logging_getLogs(input: {
  level: "error" | "warn" | "info";
  since: number;
}): Promise<{ entries: LogEntry[] }> {
  return mcp.callTool<{ entries: LogEntry[] }>("logging_getLogs", input);
}

// Auto-generated from the Ticketing MCP server's tool schema
function ticketing_createIssue(input: {
  title: string;
  body?: string;
  priority: "low" | "medium" | "high";
}): Promise<{ issueId: string }> {
  return mcp.callTool<{ issueId: string }>("ticketing_createIssue", input);
}
```

MCP servers can provide an optional [`outputSchema`](/specification/2026-07-28/server/tools#output-schema) for each tool. When an output schema is present, the host can produce precise return types (like `LogEntry` above).
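
As a rough sketch of such a generator, the code below maps a small subset of JSON Schema to TypeScript source. The helper names are hypothetical, and features such as `$ref`, `oneOf`, and named interfaces are omitted; anything unrecognized falls back to `any`.

```typescript
// Assumption: only this subset of JSON Schema is handled.
interface JsonSchema {
  type?: string;
  enum?: unknown[];
  properties?: Record<string, JsonSchema>;
  required?: string[];
  items?: JsonSchema;
}

function toTsType(schema?: JsonSchema): string {
  if (!schema) return "any";
  if (schema.enum) return schema.enum.map((v) => JSON.stringify(v)).join(" | ");
  switch (schema.type) {
    case "string":
    case "boolean":
      return schema.type;
    case "number":
    case "integer":
      return "number";
    case "array":
      return `Array<${toTsType(schema.items)}>`;
    case "object": {
      if (!schema.properties) return "Record<string, unknown>";
      const required = new Set(schema.required ?? []);
      const fields = Object.entries(schema.properties).map(([key, value]) => {
        const optional = required.has(key) ? "" : "?";
        return `${JSON.stringify(key)}${optional}: ${toTsType(value)}`;
      });
      return `{ ${fields.join("; ")} }`;
    }
    default:
      return "any";
  }
}

// Hypothetical helper: emits the source text of one typed stub.
function generateStub(tool: {
  name: string;
  inputSchema: JsonSchema;
  outputSchema?: JsonSchema;
}): string {
  // Tool names come from servers, so check them before emitting code.
  if (!/^[A-Za-z_$][A-Za-z0-9_$]*$/.test(tool.name)) {
    throw new Error(`Tool name is not a valid identifier: ${tool.name}`);
  }
  const input = toTsType(tool.inputSchema);
  const output = toTsType(tool.outputSchema);
  return [
    `function ${tool.name}(input: ${input}): Promise<${output}> {`,
    `  return mcp.callTool<${output}>(${JSON.stringify(tool.name)}, input);`,
    `}`,
  ].join("\n");
}
```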

When an output schema is absent, there are two options. Prefer the first, simpler one:

* **Use a generic type and move on.** Accept `any` or `string` and handle the unstructured output downstream. The real fix is for server authors to provide `outputSchema`.
* **Extract a typed result using a fast model**, for single-shot calls outside loops. Expose a host-brokered `extract(value, ExpectedType)` helper through the same stub-interception path as MCP tool calls so the sandbox itself never opens a network connection. The helper routes to a small model (for example, Claude Haiku or Gemini Flash) to coerce the value into `ExpectedType`. This adds per-call latency and can hallucinate or drop fields, so validate the result against `ExpectedType` before use.
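
The host side of `extract` might be sketched like this. The `callSmallModel` callback, the prompt wording, and the representation of `ExpectedType` as a description plus a type guard are assumptions; across a real sandbox boundary, the script would more likely pass a serializable schema.

```typescript
// Hypothetical representation of the expected result type.
interface ExpectedType<T> {
  description: string;
  validate: (value: unknown) => value is T;
}

// Hypothetical: runs on the host and returns the small model's reply text.
type SmallModel = (prompt: string) => Promise<string>;

function makeExtract(callSmallModel: SmallModel) {
  return async function extract<T>(value: unknown, expected: ExpectedType<T>): Promise<T> {
    const reply = await callSmallModel(
      `Return only JSON matching ${expected.description} for:\n${JSON.stringify(value)}`,
    );
    let parsed: unknown;
    try {
      parsed = JSON.parse(reply);
    } catch {
      throw new Error("extract: model reply was not valid JSON");
    }
    // Reject dropped or mistyped fields instead of passing them downstream.
    if (!expected.validate(parsed)) {
      throw new Error(`extract: result does not match ${expected.description}`);
    }
    return parsed;
  };
}

const IssueRef: ExpectedType<{ issueId: string }> = {
  description: "{ issueId: string }",
  validate: (v): v is { issueId: string } =>
    typeof v === "object" &&
    v !== null &&
    typeof (v as { issueId?: unknown }).issueId === "string",
};
```

Validation checks shape only: a well-typed but hallucinated value still passes.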

**Step 2: The model writes code against these APIs.** Rather than making separate tool calls with full results flowing through context between them, the model writes a single script. Consider a task like "find all error logs from the past hour and file a ticket for each unique error." With direct tool calling, thousands of log entries would flow through the model's context. With code, the model filters in the sandbox:

```typescript theme={null}
// Model-generated code, executes in sandbox
const logs = await logging_getLogs({
  level: "error",
  since: Date.now() - 3600000,
});

// Deduplicate inside the sandbox, not in the model's context.
// Keeps the first entry per message, so "First seen" assumes oldest-first order.
const uniqueErrors = new Map<string, LogEntry>();
for (const log of logs.entries) {
  if (!uniqueErrors.has(log.message)) {
    uniqueErrors.set(log.message, log);
  }
}

for (const [message, log] of uniqueErrors) {
  await ticketing_createIssue({
    title: `Error: ${message}`,
    body: `First seen: ${log.timestamp}\nOccurrences: ${
      logs.entries.filter((l) => l.message === message).length
    }`,
    priority: "high",
  });
}

console.log(
  `Filed ${uniqueErrors.size} tickets from ${logs.entries.length} error logs`,
);
```

**Step 3: The sandbox executes the code.** Function calls inside the sandbox are intercepted and routed to the appropriate MCP server through the host broker. The log data and ticket requests pass between the servers and the sandbox via the broker without ever entering the model's context. Only the `console.log` output, a single summary line, returns to the model.

### Choosing a Sandbox

The right sandbox depends on the language you want the model to write, your host application's language, and how much isolation you need. The table lists example runtimes rather than endorsements; evaluate maturity for your use case:

| Sandboxed language | Runtime / Library | Host language | Approach |
| - | - | - | - |
| **JavaScript** | [Deno](https://github.com/denoland/deno), `isolated-vm` | Rust / Node / CLI | V8-based runtimes with fine-grained permissions. Can disable all permissions for full lockdown. |
| **Python** | [Monty](https://github.com/pydantic/monty) *(experimental)* | Rust | Minimal Python interpreter built for AI use cases. No I/O by default. |
| **TypeScript** | [pctx](https://github.com/portofcontext/pctx) *(early-stage)* | Python / Rust | Incorporates code mode concepts as a library, with low-level Rust support. |
| **Any (via Wasm)** | [Wasmtime](https://github.com/bytecodealliance/wasmtime) | Rust / C / Go | Compile any language to Wasm and run it with capability-based security. |

Regardless of sandbox, the integration pattern is the same: the host injects function stubs, intercepts calls over an in-process or stdio channel (so network permissions can stay fully denied), and dispatches them as `tools/call` requests to MCP servers.
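
The sandbox half of that pattern can be sketched as stubs that serialize each call onto a channel and wait for a matching reply. The message format and the `createStubs` helper are assumptions; `send` stands in for whatever in-process or stdio channel the runtime provides.

```typescript
// Hypothetical reply format sent by the host.
type StubReply = { id: number; value: unknown } | { id: number; error: string };

interface Waiter {
  resolve: (value: unknown) => void;
  reject: (reason: Error) => void;
}

function createStubs(toolNames: string[], send: (line: string) => void) {
  const pending = new Map<number, Waiter>();
  let nextId = 1;

  // One async function per tool; none of them touches the network.
  const stubs: Record<string, (args: unknown) => Promise<unknown>> = {};
  for (const tool of toolNames) {
    stubs[tool] = (args) =>
      new Promise((resolve, reject) => {
        const id = nextId++;
        pending.set(id, { resolve, reject });
        send(JSON.stringify({ id, tool, args }));
      });
  }

  // Called for each reply; ids let concurrent calls complete out of order.
  function receive(line: string): void {
    const reply = JSON.parse(line) as StubReply;
    const waiter = pending.get(reply.id);
    if (!waiter) return; // unknown or already-settled id
    pending.delete(reply.id);
    if ("error" in reply) waiter.reject(new Error(reply.error));
    else waiter.resolve(reply.value);
  }

  return { stubs, receive };
}
```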

### Execution Architecture

The implementation has three components (the sandbox, the host, and the model), connected as follows:

```mermaid theme={null}
flowchart LR
    subgraph Host["MCP Host"]
        A[LLM] -->|writes code| B[Sandbox]
        B -->|function call| C[MCP Client]
        C -->|return value| B
        B -->|console output| A
    end
    C -->|tool call| D[MCP Server A]
    C -->|tool call| E[MCP Server B]
    D -->|result| C
    E -->|result| C
```

**The sandbox** runs model-generated code in an isolated environment with no direct network access. Its only interface to the outside world is through the generated function stubs, which route calls back to the host.

**The host** acts as a broker. It receives function calls from the sandbox, maps them to the correct MCP server, executes the tool call, and returns the result to the sandbox. Authorization tokens and credentials are held by the host and never exposed to the generated code.

**The model** sees only what the sandbox returns, typically the output of `console.log` statements or a final return value. This gives the model (and the client developer) precise control over what enters the context window.
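
A minimal sketch of the broker's routing role follows. The `Route` and `ServerClient` types are hypothetical, and passing the token per call is a simplification; a real client would typically attach credentials at the transport layer.

```typescript
// Hypothetical client that sends tools/call to one MCP server.
interface ServerClient {
  callTool(toolName: string, args: unknown, token: string): Promise<unknown>;
}

// Maps a sandbox function name to a server and that server's tool name.
interface Route {
  server: string;
  toolName: string;
}

class Broker {
  private readonly routes: Map<string, Route>;
  private readonly servers: Map<string, { client: ServerClient; token: string }>;

  constructor(
    routes: Map<string, Route>,
    servers: Map<string, { client: ServerClient; token: string }>,
  ) {
    this.routes = routes;
    this.servers = servers;
  }

  // The sandbox supplies only a function name and arguments.
  async handle(functionName: string, args: unknown): Promise<unknown> {
    const route = this.routes.get(functionName);
    if (!route) throw new Error(`No route for ${functionName}`);
    const server = this.servers.get(route.server);
    if (!server) throw new Error(`Server not connected: ${route.server}`);
    // The token is added here, on the host side of the boundary.
    return server.client.callTool(route.toolName, args, server.token);
  }
}
```

An explicit routing table also acts as an allowlist: generated code cannot reach a tool the host did not map.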

### Security Considerations

Programmatic tool calling introduces a code execution surface that requires careful sandboxing:

* **Per-call authorization**: The broker is still the MCP host for spec purposes. Apply the same human-in-the-loop confirmation policy to sandbox-originated calls that you apply to direct calls (see [Tools: Security](/specification/2026-07-28/server/tools#security-considerations)). Approving the script does not grant blanket approval for every tool call it makes at runtime; hosts may grant categorical approval (for example, "allow `ticketing_createIssue` for this script run") rather than prompting per iteration, but the broker must still evaluate each call against that grant.
* **Cross-server data flow**: Tool results from one server are untrusted input to another. The broker should apply the same input-review policy to brokered calls as to direct ones; output truncation alone does not prevent exfiltration.
* **Network isolation**: The sandbox should have no direct network access. All external communication flows through the host broker, which enforces authorization and access control.
* **No credential exposure**: API keys and tokens are held by the host. The generated code calls typed functions; the host adds authentication when forwarding to servers.
* **Resource limits**: Set timeouts and memory limits on sandbox execution to prevent runaway scripts.
* **Output filtering**: Validate and truncate sandbox console output before feeding it back to the model.
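
Per-call authorization and output truncation might be sketched as follows. The `askUser` callback, the three decision values, and the character limit are assumptions; this covers only those two items, not isolation or resource limits.

```typescript
// Hypothetical answers from the human-in-the-loop prompt.
type Decision = "allow_once" | "allow_for_run" | "deny";
type AskUser = (tool: string, args: unknown) => Promise<Decision>;

// Create one instance per script run so grants do not outlive the run.
class RunAuthorizer {
  private readonly grantedForRun = new Set<string>();
  private readonly askUser: AskUser;

  constructor(askUser: AskUser) {
    this.askUser = askUser;
  }

  // The broker calls this before every sandbox-originated tool call.
  async authorize(tool: string, args: unknown): Promise<void> {
    if (this.grantedForRun.has(tool)) return; // covered by a categorical grant
    const decision = await this.askUser(tool, args);
    if (decision === "deny") throw new Error(`Call to ${tool} was denied`);
    if (decision === "allow_for_run") this.grantedForRun.add(tool);
  }
}

// Caps console output and tells the model how much was cut.
function truncateOutput(text: string, maxChars = 4000): string {
  if (text.length <= maxChars) return text;
  return `${text.slice(0, maxChars)}\n[truncated ${text.length - maxChars} characters]`;
}
```

A grant for `ticketing_createIssue` skips repeat prompts inside a loop, while a call to any other tool still prompts.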

### Error Handling

MCP tool execution errors arrive as a successful response with
[`isError: true`](/specification/2026-07-28/server/tools#error-handling) rather than a transport
failure. Generated wrappers should convert this into a thrown exception so model-authored code
can use `try`/`catch`. If an uncaught error terminates the script, surface it as the script's
result so the model can self-correct; the model is responsible for reporting any partial side
effects already committed.
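
Both halves can be sketched as below. The result type is reduced to the fields used here, and `ToolError`, `unwrapResult`, and `runScript` are hypothetical names. `runScript` stands in for the sandbox runner and provides no isolation by itself.

```typescript
// Reduced shape of a tools/call result.
interface CallToolResult {
  content: Array<{ type: string; text?: string }>;
  structuredContent?: unknown;
  isError?: boolean;
}

class ToolError extends Error {}

// Hypothetical wrapper step: turn isError results into exceptions.
function unwrapResult(tool: string, result: CallToolResult): unknown {
  const text = result.content
    .filter((block) => block.type === "text")
    .map((block) => block.text ?? "")
    .join("\n");
  if (result.isError) throw new ToolError(`${tool}: ${text}`);
  return result.structuredContent ?? text; // prefer structured output
}

// Hypothetical runner: an uncaught error becomes part of the script's result.
async function runScript(
  script: (log: (line: string) => void) => Promise<void>,
): Promise<string> {
  const lines: string[] = [];
  try {
    await script((line) => lines.push(line));
  } catch (error) {
    const message = error instanceof Error ? error.message : String(error);
    lines.push(`Uncaught error: ${message}`);
  }
  return lines.join("\n");
}
```

Keeping the lines logged before the failure helps the model see which side effects were already committed.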

## Combining Both Patterns

Progressive discovery and programmatic tool calling work well together. The model uses discovery tools to identify which tools it needs, loads their schemas, and then writes a single script that calls multiple tools in one execution pass. This combination minimizes both the token cost of tool definitions *and* the token cost of tool results, keeping the model's context focused on reasoning rather than on relaying data.